# Changelog

## 0.3.0 (2026-05-11)

Full Changelog: [v0.2.0...v0.3.0](https://github.com/anthropics/anthropic-sdk-java/compare/v0.2.0...v0.3.0)

### Features

* **aws:** add AWS client for Claude Platform on AWS ([a36794d](https://github.com/anthropics/anthropic-sdk-java/commit/a36794d17d1ac12ad0b469f5e75a436535a81556))
* **client:** improve logging ([4c161dd](https://github.com/anthropics/anthropic-sdk-java/commit/4c161dd1be3eb4bbd88fc1869055634ab89ae991))


### Bug Fixes

* **aws,bedrock:** don't require Content-Type for body-less SigV4 requests ([#1229](https://github.com/anthropics/anthropic-sdk-java/issues/1229)) ([8a4b784](https://github.com/anthropics/anthropic-sdk-java/commit/8a4b7846abb338f6409ceaac8a6f5e5f77901a67))

## 0.2.0 (2026-04-09)

Full Changelog: [v0.1.1...v0.2.0](https://github.com/anthropics/anthropic-sdk-java/compare/v0.1.1...v0.2.0)

### Features

* **api:** add beta advisor tool ([17d360c](https://github.com/anthropics/anthropic-sdk-java/commit/17d360c1a8c39135a6b50a34c03f13ef2eeabb83))

## 0.1.1 (2026-04-01)

Full Changelog: [v0.1.0...v0.1.1](https://github.com/anthropics/anthropic-sdk-java/compare/v0.1.0...v0.1.1)

### Chores

* **internal:** client updates ([3300daa](https://github.com/anthropics/anthropic-sdk-java/commit/3300daab031d759976e15a7a2f5fe16be4b8c02f))
